# Roadmap
Source: https://modelcontextprotocol.io/development/roadmap

The Model Context Protocol roadmap, covering the priority areas Core Maintainers and Working Groups are driving for the next specification release and how they shape SEP review.

> [!NOTE]
>
> Last updated: **2026-11-16**

This page outlines the Core Maintainers' vision for the protocol over the coming six to twelve months, highlighting objectives targeted for the next specification update and beyond. It describes our primary strategic goals and the expected deliverables from [Working and Interest Groups](/community/working-interest-groups).

For when specification releases ship and how SEPs are scheduled into them, see the [release cycle](/community/release-cycle).

> [!NOTE]
>
> This roadmap reflects current thinking rather than firm commitments. Priorities may shift, some items may be delivered differently than described or deferred, and work not listed here may still be included in the release.

## Next Release

The next specification release is targeted for **March 30, 2027**. This replaces the earlier December 2026 target. It is the first release on the six-month [release cycle](/community/release-cycle), and it uses the planning completed in August 2026. Its Core Maintainer review window closes at the soft freeze date, **2.5 months** before the release. The [2027-03-30 release page](https://voting.modelcontextprotocol.io/p/releases/2027-03-30) lists the exact milestone dates and the SEPs targeted for the release, and the [review agenda](https://voting.modelcontextprotocol.io/p/agenda) lists the scheduled review meetings.

Planning for the September 2027 release begins in late January 2027, and planning for the March 2028 release begins in late July 2027.

SEP pull requests that were opened before the release cycle took effect remain valid. They keep their numbers, discussions, and completed decisions, and authors do not need to close and recreate them. Before its next formal review, each of these proposals needs [sponsorship](/community/sep-guidelines#sponsors) from a working group or the Core Maintainer group and an entry in the [SEP review queue](/community/release-cycle#sep-review-queue). Proposals that were already accepted remain accepted and must be Final and merged by the soft freeze date to be included in the release.

## SEP Prioritization

**[Specification Enhancement Proposals](/community/sep-guidelines) (SEPs) that fall within the priority areas below get expedited review and have the best chance of acceptance.** SEPs outside them aren't rejected automatically, but expect a longer queue and a higher bar for justification. Maintainer review time is scarce. We spend it here first.

If you're considering writing a SEP, start by identifying which priority area it belongs to and raising it with the relevant Working Group, then bring that group's support with the proposal. SEPs with a Working Group behind them and a clear line to this roadmap move fastest. See the [SEP guidelines](/community/sep-guidelines) for the full process.

Each priority area names the Core Maintainers responsible for it, and anyone interested in contributing can reach them on [Discord](/community/communication#discord). The items listed under each area are the deliverables prioritized for this roadmap period. The remainder of each area is open scope, and Working Groups are expected to define and contribute further work within it.

## Priority Areas

### 1. Agentic Messaging Primitives

Core Maintainers: [**Caitie McCaffrey**](https://github.com/CaitieM20), [**Clare Liguori**](https://github.com/clareliguori), [**Peter Alexander**](https://github.com/poita)

Agentic workloads need [messaging patterns](/specification/2026-07-28/basic/patterns) beyond request and response: work that runs for minutes, servers that push, results that stream, and a way to steer work mid-flight. MCP has grown a set of concepts for this, including [Tasks](/extensions/tasks/overview), [`subscriptions/listen`](/specification/2026-07-28/basic/patterns/subscriptions), and [progress notifications](/specification/2026-07-28/basic/patterns/progress), spread across multiple Working Groups. The risk is three answers to "the server isn't done yet" that don't share a lifecycle, a cancellation model, or an error surface. We want them to compose.
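
To make "compose" concrete, here is a minimal sketch of what a shared lifecycle could look like: one set of states, one cancellation rule, and one error field, whichever primitive started the work. `Operation`, `State`, and the state names are hypothetical and do not come from the specification.

```python
from dataclasses import dataclass, field
from enum import Enum
from typing import Optional


class State(Enum):
    # Hypothetical states, not taken from the MCP specification.
    RUNNING = "running"
    COMPLETED = "completed"
    FAILED = "failed"
    CANCELLED = "cancelled"


@dataclass
class Operation:
    """Hypothetical wrapper for any "not done yet" primitive."""

    kind: str  # e.g. "task" or "subscription"
    state: State = State.RUNNING
    error: Optional[str] = None
    updates: list = field(default_factory=list)

    def _require_running(self) -> None:
        if self.state is not State.RUNNING:
            raise RuntimeError(f"{self.kind} is already {self.state.value}")

    def report(self, update: str) -> None:
        # Progress and pushed events are accepted only while running.
        self._require_running()
        self.updates.append(update)

    def complete(self) -> None:
        self._require_running()
        self.state = State.COMPLETED

    def fail(self, message: str) -> None:
        # Every kind of operation reports failure through the same field.
        self._require_running()
        self.state, self.error = State.FAILED, message

    def cancel(self) -> bool:
        # Cancelling finished work is a no-op, so racing a completion is safe.
        if self.state is not State.RUNNING:
            return False
        self.state = State.CANCELLED
        return True


task, subscription = Operation("task"), Operation("subscription")
task.report("50%")
task.complete()
cancelled = [op.cancel() for op in (task, subscription)]
print(cancelled)
```

The client cancels both operations with the same call and does not need to know which primitive it is holding.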

**This roadmap period:**

* **Server-initiated events**: [Tasks & Events WG](/community/working-groups/tasks-events). Channels and subscriptions for push delivery, including webhooks. As we take on asynchronous workloads through Tasks and other events, we need extensions that let servers tell clients when work has finished, so clients don't have to rely solely on expensive polling.
* **A composition review**: [Tasks & Events](/community/working-groups/tasks-events) and Transports WGs, with the [Agents](/community/interest-groups/agents) IG. Primitives in the making, such as Tasks and Triggers, need to compose cleanly with each other and fit concrete use cases.
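
The cost that server-initiated events aim to remove can be illustrated with a small sketch. It assumes a client that polls at a fixed interval, starting one interval after the work begins, and compares it with push delivery. `polling_cost`, `EventChannel`, and the timings are hypothetical, and the in-process callback merely stands in for a subscription or webhook.

```python
import math
from collections import defaultdict


def polling_cost(duration_s: int, interval_s: int) -> tuple[int, int]:
    """Return (requests sent, seconds between completion and detection)."""
    # Assumption: polls happen at interval_s, 2 * interval_s, and so on.
    requests = math.ceil(duration_s / interval_s)
    return requests, requests * interval_s - duration_s


class EventChannel:
    """Hypothetical push channel; a callback stands in for a webhook."""

    def __init__(self) -> None:
        self._subscribers = defaultdict(list)

    def subscribe(self, task_id: str, callback) -> None:
        self._subscribers[task_id].append(callback)

    def publish(self, task_id: str, event: str) -> int:
        # Deliver once to each subscriber and return the delivery count.
        callbacks = self._subscribers.get(task_id, [])
        for callback in callbacks:
            callback(event)
        return len(callbacks)


# Illustrative numbers: 95 seconds of work, polled every 10 seconds.
requests, delay = polling_cost(duration_s=95, interval_s=10)

received = []
channel = EventChannel()
channel.subscribe("task-1", received.append)
deliveries = channel.publish("task-1", "completed")
print(requests, delay, deliveries)
```

Shortening the interval reduces the detection delay but increases the request count, while push delivery sends one message per subscriber however long the work runs.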

Beyond these, we expect continued work on Tasks ([SEP-2663](/seps/2663-tasks-extension)) toward eventual inclusion of the extension in the core protocol.

### 2. HTTP-Native Transport Unification and Hardening

Core Maintainers: [**Kurtis Van Gent**](https://github.com/kurtisvg), [**Nick Cooper**](https://github.com/nickcoai)

The [2026-07-28 release](/specification/2026-07-28/changelog) made a remote MCP server a normal HTTP workload, and we increasingly rely on HTTP specifics such as headers and status codes to carry transport-level information. As a result, every HTTP-native feature either needs a second, stdio-specific design or doesn't work locally. SDKs maintain two transport pipelines, and protocol metadata is now duplicated across HTTP headers and message fields, which servers have to cross-validate. We want one transport model, with standard HTTP practice on top of it.
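
The cross-validation burden looks roughly like the sketch below, which assumes the JSON-RPC `method` field is mirrored in a request header. The header name `x-example-method` and the function `check_metadata` are hypothetical placeholders, not names from the specification.

```python
import json

# Hypothetical header name, chosen for illustration only.
METHOD_HEADER = "x-example-method"


def check_metadata(headers: dict[str, str], body: bytes) -> dict:
    """Parse a JSON-RPC message and reject header/body disagreement."""
    message = json.loads(body)
    # HTTP field names are case-insensitive, so normalize before lookup.
    normalized = {name.lower(): value for name, value in headers.items()}
    header_method = normalized.get(METHOD_HEADER)
    if header_method is None:
        raise ValueError("missing method header")
    if header_method != message.get("method"):
        # A proxy may have routed on the header while the server acts on the body.
        raise ValueError("header and body disagree on method")
    return message


body = json.dumps({"jsonrpc": "2.0", "id": 1, "method": "tools/call"}).encode()
accepted = check_metadata({"X-Example-Method": "tools/call"}, body)

try:
    check_metadata({"X-Example-Method": "tools/list"}, body)
    rejected = False
except ValueError:
    rejected = True
print(accepted["method"], rejected)
```

A stdio connection carries no headers, so a check like this has no counterpart there and the two transports end up on separate code paths.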

**This roadmap period:**

* **HTTP over stdio**: Transports WG. Streamable HTTP as the single binding, spoken over stdin/stdout for local servers. We believe we can use HTTP/2 over stdio to get multiplexed HTTP transport while retaining the security and lifecycle guarantees of a subprocess.
* **Caching**: Transports WG. The most recent protocol revision added `ttlMs` and `cacheScope` to list results and resource reads ([SEP-2549](/seps/2549-TTL-for-list-results)). We want to extend this caching approach to support ETags, which should allow versioning the results of primitives, in particular tool calls.
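
HTTP/2 can multiplex over a single byte stream because every frame carries a stream identifier. The sketch below shows only that idea, using the 9-byte frame header from RFC 9113 with DATA frames. It is not a working HTTP/2 implementation: the connection preface, SETTINGS, HEADERS, and flow control are omitted, an in-memory buffer stands in for a subprocess's stdout, and the function names are hypothetical.

```python
import io
import struct

DATA, END_STREAM = 0x0, 0x1  # frame type and flag values from RFC 9113


def write_frame(pipe, stream_id: int, payload: bytes, end: bool = False) -> None:
    # Header layout: 24-bit length, 8-bit type, 8-bit flags,
    # then 1 reserved bit and a 31-bit stream identifier.
    flags = END_STREAM if end else 0
    header = len(payload).to_bytes(3, "big")
    header += struct.pack(">BBI", DATA, flags, stream_id & 0x7FFFFFFF)
    pipe.write(header + payload)


def read_streams(pipe) -> tuple[dict[int, bytes], list[int]]:
    """Reassemble interleaved DATA frames and record completion order."""
    streams, finished = {}, []
    while header := pipe.read(9):
        length = int.from_bytes(header[:3], "big")
        _frame_type, flags, raw_id = struct.unpack(">BBI", header[3:])
        stream_id = raw_id & 0x7FFFFFFF  # ignore the reserved bit
        streams[stream_id] = streams.get(stream_id, b"") + pipe.read(length)
        if flags & END_STREAM:
            finished.append(stream_id)
    return streams, finished


# Assumption: BytesIO stands in for the server subprocess's stdout.
pipe = io.BytesIO()
write_frame(pipe, 1, b"slow-")
write_frame(pipe, 3, b"fast", end=True)
write_frame(pipe, 1, b"result", end=True)
pipe.seek(0)
streams, finished = read_streams(pipe)
print(streams, finished)
```

Stream 3 finishes while stream 1 is still open, so a slow response does not block a fast one on the shared pipe.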

Beyond these, we want to look at standardized error handling across all surfaces, capability scoping for tool lists after [SEP-2575](/seps/2575-stateless-mcp), and a secure way to provide servers with configuration options.

### 3. Agent Identity and Enterprise-Ready Security

Core Maintainers: [**Paul Carleton**](https://github.com/pcarleton), [**Den Delimarsky**](https://github.com/localden)

MCP authorization assumes a person with a browser at consent time. Increasingly, the caller is an agent: a cloud workload with its own identity, an agent acting for a user who isn't present, or one spawning sub-agents that should get narrower authority than their parent. Existing MCP servers lean on pasted API keys and long-lived refresh tokens. We need a standardized way for MCP servers to handle agent identities, and we will continue improving security by adopting existing standards.
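
As one example of narrower authority, a short sketch follows of an RFC 8693 token exchange request body that asks for a subset of the parent's scopes on behalf of a sub-agent. The parameter names and URNs come from RFC 8693. The function, tokens, scope names, and server URL are hypothetical, and how MCP will profile the exchange is still open.

```python
from urllib.parse import parse_qs, urlencode

# Identifiers defined by RFC 8693.
GRANT_TYPE = "urn:ietf:params:oauth:grant-type:token-exchange"
ACCESS_TOKEN_TYPE = "urn:ietf:params:oauth:token-type:access_token"
JWT_TYPE = "urn:ietf:params:oauth:token-type:jwt"


def build_exchange_body(parent_token: str, agent_jwt: str, parent_scopes: set,
                        requested_scopes: set, resource: str) -> str:
    """Hypothetical helper that builds the form-encoded request body."""
    # Fail early unless the request is a non-empty subset of the parent's scopes.
    if not requested_scopes or not requested_scopes <= parent_scopes:
        raise ValueError("requested scopes must be a subset of the parent's")
    return urlencode({
        "grant_type": GRANT_TYPE,
        "subject_token": parent_token,  # the party being acted for
        "subject_token_type": ACCESS_TOKEN_TYPE,
        "actor_token": agent_jwt,  # the party doing the acting
        "actor_token_type": JWT_TYPE,
        "scope": " ".join(sorted(requested_scopes)),
        "resource": resource,
    })


# Hypothetical tokens, scopes, and server URL.
parent = {"files:read", "files:write"}
body = build_exchange_body("parent-token", "agent-jwt", parent,
                           {"files:read"}, "https://mcp.example.com/mcp")
fields = parse_qs(body)

try:
    build_exchange_body("parent-token", "agent-jwt", parent,
                        {"admin"}, "https://mcp.example.com/mcp")
    escalation_blocked = False
except ValueError:
    escalation_blocked = True
print(fields["scope"], escalation_blocked)
```

The subset check here is only a client-side convenience. The authorization server decides what the issued token may do and has to enforce the limit itself.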

**This roadmap period:**

* **DPoP**: Agent Identity WG (forming during this roadmap period). Finalize the specification for Demonstrating Proof of Possession (DPoP) and drive its widespread adoption.
* **Agent identity and delegation**: Agent Identity WG. We want an opinionated way for agents to reach MCP servers using either their own identity or a user-delegated one. The work will focus on [Workload Identity Federation](https://github.com/modelcontextprotocol/ext-auth/blob/main/specification/experimental/workload-identity-federation.mdx), the Identity Assertion JWT Authorization Grant (ID-JAG) used by [Enterprise-Managed Authorization](/extensions/auth/enterprise-managed-authorization), and [RFC 8693](https://www.rfc-editor.org/rfc/rfc8693) token exchange, coordinated with the IETF OAuth and [WIMSE](https://datatracker.ietf.org/wg/wimse/about/) working groups.
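
DPoP binds each request to a key the client holds, so a stolen access token is not enough on its own. The sketch below covers only the proof's claims as defined in RFC 9449 (`jti`, `htm`, `htu`, `iat`, `ath`). Signing the proof, checking its key against the token's binding, and tracking `jti` values against replay are all omitted, so this is not a secure verifier. The function names, URL, and 60-second window are hypothetical.

```python
import base64
import hashlib
import time
import uuid
from urllib.parse import urlsplit, urlunsplit


def token_hash(access_token: str) -> str:
    # ath: unpadded base64url encoding of the token's SHA-256 hash.
    digest = hashlib.sha256(access_token.encode("ascii")).digest()
    return base64.urlsafe_b64encode(digest).rstrip(b"=").decode("ascii")


def target_uri(url: str) -> str:
    # htu: the request URI without its query and fragment.
    parts = urlsplit(url)
    return urlunsplit((parts.scheme, parts.netloc, parts.path, "", ""))


def proof_claims(method: str, url: str, access_token: str) -> dict:
    """Claims a client would sign with its private key (signing omitted)."""
    return {
        "jti": str(uuid.uuid4()),
        "htm": method,
        "htu": target_uri(url),
        "iat": int(time.time()),
        "ath": token_hash(access_token),
    }


def claims_match(claims: dict, method: str, url: str, access_token: str,
                 max_skew_s: int = 60) -> bool:
    # Assumption: a 60-second window; the acceptable age is a server choice.
    return (claims["htm"] == method
            and claims["htu"] == target_uri(url)
            and claims["ath"] == token_hash(access_token)
            and abs(time.time() - claims["iat"]) <= max_skew_s)


url = "https://mcp.example.com/mcp?x=1"  # hypothetical endpoint
claims = proof_claims("POST", url, "token-a")
same_request = claims_match(claims, "POST", url, "token-a")
other_token = claims_match(claims, "POST", url, "token-b")
print(same_request, other_token)
```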

Beyond these, several other agent identity topics are under discussion and may come into scope as the Working Group forms, including human-presence attestation for distinguishing interactive clients from headless agents.

### 4. Improved Primitives

Core Maintainers: [**Kurtis Van Gent**](https://github.com/kurtisvg), [**Peter Alexander**](https://github.com/poita), [**Den Delimarsky**](https://github.com/localden)

MCP's tool calling interface has served us well. However, `tools/call` can return both `content` and `structuredContent` in the same result, which has confused server and client authors alike and produced diverging implementations. We want to spend this roadmap period reshaping the `tools/call` interface for more consistent semantics. We also hear repeatedly from the community that servers need more options to guide clients through large sets of tools, resources, and other primitives, so we're starting a dedicated effort around **progressive discovery** to define what an experimental server-side discovery mechanism would look like.
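
A small sketch shows how the divergence can arise: two clients receive the same `tools/call` result and hand different information to the model. The weather payload and both client policies are hypothetical and do not describe any particular implementation.

```python
import json

# Hypothetical result in which the two fields differ in fidelity.
result = {
    "content": [{"type": "text", "text": "It is 21 C in Paris."}],
    "structuredContent": {"city": "Paris", "tempC": 21, "humidity": 40},
}


def text_first(tool_result: dict) -> str:
    # Hypothetical client A: forwards text blocks, ignores structured data.
    blocks = tool_result.get("content", [])
    return "\n".join(b["text"] for b in blocks if b["type"] == "text")


def structured_first(tool_result: dict) -> str:
    # Hypothetical client B: prefers structured data, falls back to text.
    structured = tool_result.get("structuredContent")
    if structured is None:
        return text_first(tool_result)
    return json.dumps(structured, sort_keys=True)


seen_by_a, seen_by_b = text_first(result), structured_first(result)
print(seen_by_a)
print(seen_by_b)
```

Only the second client's model sees the humidity value, and the server author cannot tell in advance which behavior a given client will have.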

**This roadmap period:**

* **Tool result shape**: Core Primitives WG (forming during this roadmap period). Redesign the `tools/call` interface to resolve differences in fidelity between return types and to streamline the handling of structured and unstructured output.
* **Progressive discovery**: Core Primitives WG. Clients learn a server's tools and resources as they need them instead of ingesting the full catalog up front. This includes defining how discovery interacts with the caching work under [HTTP-Native Transport Unification and Hardening](#2-http-native-transport-unification-and-hardening).
* **Primitive annotations**: Core Primitives WG. [Content annotations](/specification/2026-07-28/server/resources#annotations) in the specification declare a piece of content's intended audience and priority. Applying them to tool results and resources could resolve the visibility confusion described in [SEP-2200](https://github.com/modelcontextprotocol/modelcontextprotocol/pull/2200), but most implementers haven't adopted these annotations and may not be aware of their purpose. If they aren't useful, we should consider deprecating them.
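
For the annotations item, a client that honors `audience` and `priority` might route content as in this minimal sketch. The `visible_to` helper and the sample blocks are hypothetical, and the defaults for unannotated content (visible to everyone, priority 0.5) are assumptions rather than specified behavior.

```python
DEFAULT_PRIORITY = 0.5  # assumption for content without a priority


def visible_to(role: str, blocks: list[dict]) -> list[str]:
    """Return the text intended for `role`, highest priority first."""
    selected = []
    for block in blocks:
        annotations = block.get("annotations", {})
        audience = annotations.get("audience")
        # Assumption: a missing audience means the block is for everyone.
        if audience is None or role in audience:
            priority = annotations.get("priority", DEFAULT_PRIORITY)
            selected.append((priority, block["text"]))
    selected.sort(key=lambda item: item[0], reverse=True)
    return [text for _, text in selected]


# Hypothetical tool result content.
blocks = [
    {"type": "text", "text": "raw rows",
     "annotations": {"audience": ["assistant"], "priority": 0.2}},
    {"type": "text", "text": "summary",
     "annotations": {"audience": ["user", "assistant"], "priority": 0.9}},
    {"type": "text", "text": "footnote"},
]

for_user = visible_to("user", blocks)
for_model = visible_to("assistant", blocks)
print(for_user, for_model)
```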

In addition, the [File Uploads WG](/community/working-groups/file-uploads) continues its work on scoped file operations and filesystem-like resource semantics (range reads, hierarchical listing).
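
Progressive discovery has no defined mechanism yet, but the general shape can be sketched as a two-step lookup: search for short summaries, then load a full definition only for the tool being used. Everything here (`Catalog`, `search`, `describe`, `LazyClient`, and the tool names) is hypothetical.

```python
class Catalog:
    """Hypothetical server-side catalog; these are not MCP methods."""

    def __init__(self, tools: dict[str, dict]) -> None:
        self._tools, self.describe_calls = tools, 0

    def search(self, query: str) -> list[str]:
        # Return only names whose description mentions the query.
        needle = query.lower()
        return sorted(name for name, tool in self._tools.items()
                      if needle in tool["description"].lower())

    def describe(self, name: str) -> dict:
        self.describe_calls += 1
        return self._tools[name]


class LazyClient:
    """Loads each definition on first use and keeps it afterwards."""

    def __init__(self, catalog: Catalog) -> None:
        self._catalog, self.loaded = catalog, {}

    def definition(self, name: str) -> dict:
        # Assumption: entries never expire; a real cache needs invalidation.
        if name not in self.loaded:
            self.loaded[name] = self._catalog.describe(name)
        return self.loaded[name]


catalog = Catalog({
    "create_invoice": {"description": "Create an invoice"},
    "void_invoice": {"description": "Void an invoice"},
    "send_email": {"description": "Send an email"},
})
client = LazyClient(catalog)
matches = catalog.search("invoice")
client.definition(matches[0])
client.definition(matches[0])  # served locally the second time
print(matches, list(client.loaded))
```

A client that holds only part of the catalog still needs to know when those parts go stale, which is where discovery meets the caching work.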

### 5. Improved SDK Developer Experience

Core Maintainers: [**Den Delimarsky**](https://github.com/localden), [**David Soria Parra**](https://github.com/dsp-ant)

Our SDKs, reference servers, and quickstarts are maintained by hand. While this works, we believe the specification and a human-reviewed conformance test suite can serve as the source of truth from which more of these artifacts are derived, so that both SDKs and examples are regenerated and revalidated as part of each release rather than repaired after it.
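
In miniature, the regenerate-and-revalidate loop could look like this sketch: deterministic generation from a schema, gated by hand-reviewed conformance cases. The schema format, `generate`, `run_conformance`, and the cases are hypothetical toys, unrelated to the real schema or conformance suite.

```python
# Hypothetical stand-in for the specification: field name to type name.
SCHEMA = {"name": "str", "count": "int"}

# Hypothetical human-reviewed cases: (label, message, expected verdict).
CASES = [
    ("valid", {"name": "a", "count": 1}, True),
    ("missing field", {"name": "a"}, False),
    ("wrong type", {"name": "a", "count": "1"}, False),
]


def generate(schema: dict[str, str]) -> str:
    """Emit validator source; sorting keeps the output deterministic."""
    checks = " and ".join(
        f"isinstance(msg.get({field!r}), {type_name})"
        for field, type_name in sorted(schema.items())
    )
    return f"def validate(msg):\n    return {checks}\n"


def run_conformance(source: str, cases: list) -> list[str]:
    """Load the generated code and return the labels of failing cases."""
    namespace = {}
    exec(source, namespace)  # the source was generated locally just above
    validate = namespace["validate"]
    return [label for label, msg, expected in cases if validate(msg) != expected]


failures = run_conformance(generate(SCHEMA), CASES)
# An incomplete schema generates code that the cases catch.
drifted = run_conformance(generate({"name": "str"}), CASES)
print(failures, drifted)
```

A failure points at either the generator or the schema, so fixes land in the source of truth instead of in the generated artifact.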

**This roadmap period:**

* **The extension contract**: [SDK WG](/community/working-groups/sdk) with the Core Maintainers. Define which role an extension binds (host, client, server, agent) and what each role does when the capability is declared, what SDKs must support natively, and how extensions are packaged. Capability additions are handled as versioned changes to the extension, and auth is treated as its own area.
* **The generated-artifacts experiment**: [SDK WG](/community/working-groups/sdk). Generate a candidate [Tier 1 SDK](/community/sdk-tiers) and its companion quickstart examples from the specification, validate both against the [conformance test suite](/community/sdk-tiers#conformance-testing), and publish findings with a recommendation for the next cycle, including which layers should use deterministic codegen and which should be model-assisted.
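
Two parts of the extension contract, role binding and versioned capability additions, can be sketched as data plus a check. The four roles come from the list above. The `Extension` descriptor, its fields, the `(major, minor)` version scheme, and the sample extension are hypothetical.

```python
from dataclasses import dataclass, replace

ROLES = frozenset({"host", "client", "server", "agent"})


@dataclass(frozen=True)
class Extension:
    """Hypothetical descriptor; not a format defined by MCP."""

    name: str
    version: tuple[int, int]  # assumption: (major, minor)
    obligations: dict[str, str]  # role to duty once the capability is declared
    capabilities: frozenset[str]

    def __post_init__(self) -> None:
        unknown = set(self.obligations) - ROLES
        if unknown:
            raise ValueError(f"unknown roles: {sorted(unknown)}")


def is_valid_revision(old: Extension, new: Extension) -> bool:
    # Adding a capability requires a strictly newer version.
    added = new.capabilities - old.capabilities
    return not added or new.version > old.version


v1 = Extension(
    name="example-ext",
    version=(1, 0),
    obligations={"server": "emit events", "client": "handle events"},
    capabilities=frozenset({"events"}),
)
unversioned = replace(v1, capabilities=v1.capabilities | {"replay"})
versioned = replace(unversioned, version=(1, 1))
print(is_valid_revision(v1, unversioned), is_valid_revision(v1, versioned))
```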

Beyond these, we want to revisit ownership and freshness expectations for the reference servers and quickstart repositories, and treat spec clarity issues surfaced by generation failures as documentation bugs.

## Get Involved

Every priority area above has a Working Group behind it or forming around it, and all of them have room for more contributors. There are several ways to participate:

* **Join a Working Group or Interest Group**: see the [Working and Interest Groups](/community/working-interest-groups) page and the [community channels](/community/communication).
* **Propose or comment on a SEP**: read the [SEP guidelines](/community/sep-guidelines), then open one or weigh in.
* **Start an experimental extension**: [SEP-2133](/seps/2133-extensions) lets any WG or IG experiment in an `experimental-ext-` repository before a formal SEP.
* **Contribute directly**: the [contributing guide](/community/contributing) covers the specification, SDKs, and tooling.